# Plausibility bands — California (and federal, always loaded)

These are rough plausibility ranges, not computations. If a student-entered due date falls outside the range, the `/legal-clinic:deadlines --add` flow flags it for re-check. The skill does **not** compute — it catches gross arithmetic errors in the student's own work. Every citation here is `[model knowledge — verify]` unless the supervisor has replaced it with a connector-retrieved or user-provided source.
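
A minimal sketch of that flagging logic, assuming each table row is stored as a minimum and maximum number of calendar days. The names `Band` and `needs_recheck`, the sample dates, and the 30-34 day width are hypothetical illustrations and do not describe the skill's actual internals.

```python
from dataclasses import dataclass
from datetime import date


@dataclass(frozen=True)
class Band:
    """Hypothetical representation of one table row."""
    name: str
    min_days: int  # earliest plausible due date, in calendar days after the trigger
    max_days: int  # latest plausible due date, in calendar days after the trigger


def needs_recheck(trigger: date, entered_due: date, band: Band) -> bool:
    """Return True if the student's date falls outside the band.

    No due date is computed or suggested; the entry is only compared to a range.
    """
    elapsed = (entered_due - trigger).days
    return not (band.min_days <= elapsed <= band.max_days)


# Assumption: "~30 days" is widened to 30-34 to tolerate weekend/holiday rollover.
ca_answer = Band("CA answer to complaint (non-UD)", 30, 34)
served = date(2025, 3, 3)

print(needs_recheck(served, date(2025, 4, 2), ca_answer))  # False (30 days out)
print(needs_recheck(served, date(2025, 5, 2), ca_answer))  # True (60 days out)
```

A `False` result means only that the date is plausible. An entry that is off by a day or two can still sit inside the band, so the student's own computation remains the controlling work.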

## How to use

- One row per deadline type the clinic sees regularly.
- Typical range is a plausibility window, not a holding.
- Cite the governing rule in the Notes column so the student has a source to recompute against.
- Computation-of-time rules (e.g., CCP § 12 and § 12a for CA; FRCP 6 for federal) apply to every entry; restate them in Notes when relevant.

## California

| Deadline type | Typical range from triggering event | Notes |
|---|---|---|
| CA UD response (post-AB 2347) | ~10-14 calendar days after service | Computed in court days per CCP § 1167 + § 12a; confirm against the current rule |
| CA answer to complaint (non-UD) | ~30 days after service | CCP § 412.20 / § 430.40; confirm |
| CA demurrer / MTD | ~30 days after service | Filed in lieu of answer; CCP § 430.40 |
| Notice of appeal (CA civil) | ~60 days after notice of entry | CRC 8.104; confirm triggering event (notice served vs. mailed) |
| CA statute of limitations — personal injury | ~2 years from injury | CCP § 335.1; discovery rule complications |
| CA statute of limitations — written contract | ~4 years from breach | CCP § 337 |
| CA statute of limitations — oral contract | ~2 years from breach | CCP § 339 |
| CA statute of limitations — fraud | ~3 years from discovery | CCP § 338(d) |
| CA small claims appeal | ~30 days after clerk mails notice of entry | CCP § 116.710; limited de novo scope |
| CA FEHA right-to-sue lawsuit | ~1 year from the date of the CRD right-to-sue notice | Gov. Code § 12965; older accrual rules may apply pre-amendment |
| CA unlawful-detainer post-judgment — motion to stay | ~5 calendar days | CCP § 918, local rules; emergency timelines |
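
The UD response row is counted in court days, so its calendar length depends on the day of service and on any court holidays in the window. A minimal sketch of that count, assuming a 10-court-day period under CCP § 1167 (confirm against the current rule). The name `add_court_days`, the service dates, and the holiday set are hypothetical; a real count needs the court's own holiday calendar.

```python
from datetime import date, timedelta


def add_court_days(start: date, n: int, holidays: frozenset = frozenset()) -> date:
    """Hypothetical helper: return the n-th court day after `start`.

    The start day itself is excluded; weekends and listed holidays are skipped.
    """
    day = start
    counted = 0
    while counted < n:
        day += timedelta(days=1)
        if day.weekday() < 5 and day not in holidays:  # Monday=0 ... Friday=4
            counted += 1
    return day


# Served on a Monday, with no holidays in the window.
plain = add_court_days(date(2025, 3, 3), 10)
print(plain, (plain - date(2025, 3, 3)).days)  # 2025-03-17 14

# Served on a Friday; assumption: the court is closed on these two days.
closed = frozenset({date(2025, 11, 27), date(2025, 11, 28)})
stretched = add_court_days(date(2025, 11, 14), 10, closed)
print(stretched, (stretched - date(2025, 11, 14)).days)  # 2025-12-02 18
```

The same 10 court days span 14 calendar days in one case and 18 in the other, which is why a student should recount in court days instead of trusting the calendar gap.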

## Federal (always loaded alongside any state)

| Deadline type | Typical range from triggering event | Notes |
|---|---|---|
| Federal civil answer (Rule 12(a)) | ~21 days after service; if service is waived, 60 days after the waiver request was sent (90 if sent outside any US judicial district) | FRCP 12(a); confirm by service method |
| Federal MTD / Rule 12 motion | Same as answer window | Filed in lieu of answer; FRCP 12(b) |
| Notice of appeal (federal civil) | ~30 days after judgment entry | FRAP 4(a)(1)(A); 60 days if US is a party (FRAP 4(a)(1)(B)) |
| Rule 4 service of process | 90 days after complaint filed | FRCP 4(m); court may extend |
| Rule 26(f) conference | Before scheduling order, typically ~21 days before Rule 16 | FRCP 26(f); local rules vary |
| Asylum one-year filing rule | ~1 year from most recent entry | 8 USC § 1158(a)(2)(B); exceptions exist |
| EOIR / immigration court — typical response/motion | Per NTA or order — no universal default | Read the order; do not assume |
| Motion for reconsideration (EOIR) | ~30 days after final order | 8 CFR § 1003.23(b)(1); confirm |
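| Habeas petition (§ 2254, 1-year SOL) | ~1 year from the date the state judgment became final, or from a later trigger such as new fact/law | 28 USC § 2244(d); tolled while a properly filed state post-conviction application is pending (§ 2244(d)(2)) |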
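
For the federal answer row, the service method changes both the length of the window and the event it runs from. A minimal sketch of that lookup, before any FRCP 6(a) weekend/holiday adjustment. The names `ANSWER_WINDOWS` and `unadjusted_answer_date`, the method keys, and the dates are hypothetical, and special cases such as government defendants are left out.

```python
from datetime import date, timedelta

# Hypothetical table: service method -> (triggering event, calendar days).
ANSWER_WINDOWS = {
    "served": ("date of service", 21),
    "waived_domestic": ("date the waiver request was sent", 60),
    "waived_abroad": ("date the waiver request was sent", 90),
}


def unadjusted_answer_date(method: str, trigger: date) -> date:
    """Return trigger + window, with no weekend or holiday adjustment."""
    _event, days = ANSWER_WINDOWS[method]
    return trigger + timedelta(days=days)


trigger = date(2025, 3, 3)
print(unadjusted_answer_date("served", trigger))           # 2025-03-24
print(unadjusted_answer_date("waived_domestic", trigger))  # 2025-05-02
print(unadjusted_answer_date("waived_abroad", trigger))    # 2025-06-01
```

The last date is a Sunday, so FRCP 6(a) would still move it forward. Counting from the day the waiver was signed instead of the day the request was sent produces a date that is too late.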

## Computation-of-time reminder

- **California courts:** CCP § 12 (excludes first day, includes last), § 12a (extends to next court day if deadline falls on weekend/holiday), § 1013 (extensions for service by mail or fax) and § 1010.6 (extension for electronic service). The service-method extensions do not extend the time to file a notice of appeal.
- **Federal courts:** FRCP 6(a) (calendar-day counting, weekend/holiday extension), FRCP 6(d) (3 days added after the 6(a) period would otherwise expire, for service by mail and certain other methods, but not for electronic service).
- **Local rules:** Always confirm. This band file is a plausibility check, not a substitute for the court's own rule.
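
The counting rules above can be sketched for a forward-running period stated in calendar days. This is a minimal illustration for checking work by hand, and the skill itself does not compute dates. The function names, the 30-day period, and the service date are hypothetical, and holidays are assumed to come from the court's own calendar.

```python
from datetime import date, timedelta


def roll_forward(day: date, holidays: frozenset = frozenset()) -> date:
    """Hypothetical helper: move past Saturdays, Sundays, and listed holidays."""
    while day.weekday() >= 5 or day in holidays:
        day += timedelta(days=1)
    return day


def period_end(trigger: date, days: int, holidays: frozenset = frozenset()) -> date:
    """Exclude the trigger day, include the last day, then roll forward.

    Same shape as CCP 12 + 12a and FRCP 6(a)(1).
    """
    return roll_forward(trigger + timedelta(days=days), holidays)


def federal_end_after_mail(served: date, days: int,
                           holidays: frozenset = frozenset()) -> date:
    """Add the FRCP 6(d) 3 days after the 6(a) end date, then roll again."""
    base = period_end(served, days, holidays)
    return roll_forward(base + timedelta(days=3), holidays)


# Assumption: a 30-day period whose 30th day (2025-04-05) is a Saturday.
served = date(2025, 3, 6)
print(period_end(served, 30))              # 2025-04-07
print(federal_end_after_mail(served, 30))  # 2025-04-10
```

The order of operations matters: adding 33 days in one step gives 2025-04-08, two days earlier than rolling first and then adding three.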
