# Plausibility bands — Illinois (placeholder structure)

**This file is a starting structure. Supervisor: fill in the typical ranges and citations before relying on `/legal-clinic:deadlines` plausibility checks for IL matters.** Until the ranges are filled in, every entry the skill accepts carries `warnings: no-plausibility-band` and the check is effectively off.

Every citation here is `[model knowledge — verify]` unless replaced with a connector-retrieved or supervisor-provided source.

## How to use

- One row per deadline type the clinic sees regularly.
- Typical range is a plausibility window, not a holding.
- Cite the governing rule in the Notes column so the student has somewhere to recompute against.
- Computation-of-time rules (735 ILCS 5/1-109 in Illinois; FRCP 6 federal) apply to every entry.
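
A minimal sketch of how a plausibility window can be applied, assuming each row reduces to a minimum and maximum number of calendar days from the triggering event. `Band`, `check_plausibility`, the `outside-band` message, and the 21 to 24 day window are hypothetical; only the `no-plausibility-band` warning comes from this file, and the skill's actual logic may differ.

```python
from dataclasses import dataclass
from datetime import date
from typing import Optional


@dataclass(frozen=True)
class Band:
    """Hypothetical representation of one filled-in table row."""
    min_days: int
    max_days: int
    cite: str  # governing rule from the Notes column


def check_plausibility(trigger: date, proposed: date, band: Optional[Band]) -> list[str]:
    """Return warnings for a proposed deadline; an empty list means plausible."""
    if band is None:
        # Row not filled in: accept the entry but flag that no check ran.
        return ["no-plausibility-band"]
    elapsed = (proposed - trigger).days
    if band.min_days <= elapsed <= band.max_days:
        return []
    # Hypothetical warning text that points the student back to the rule.
    return [f"outside-band: {elapsed} days; recompute against {band.cite}"]


# Assumed window: 21 days plus a few days of slack for weekend or holiday rollover.
federal_answer = Band(min_days=21, max_days=24, cite="FRCP 12(a)")
served = date(2025, 3, 3)

print(check_plausibility(served, date(2025, 3, 24), federal_answer))  # []
print(check_plausibility(served, date(2025, 4, 2), federal_answer))
print(check_plausibility(served, date(2025, 4, 2), None))  # ['no-plausibility-band']
```

An empty result means only that the date is not obviously wrong. The student still recomputes it against the cited rule.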

## Illinois

| Deadline type | Typical range from triggering event | Notes |
|---|---|---|
| IL answer to complaint | `[FILL IN — typically ~30 days after service]` | 735 ILCS 5/2-602; confirm and cite |
| IL forcible entry & detainer (eviction) response | `[FILL IN — short, often days not weeks]` | 735 ILCS 5/9-106.1 and local rule; confirm |
| IL 735 ILCS 5/9-209 notice (nonpayment of rent) | `[FILL IN — 5-day notice]` | Cure period; confirm against statute |
| IL 735 ILCS 5/9-210 notice (breach of lease) | `[FILL IN — 10-day notice]` | Confirm |
| IL RLTO (Chicago) — security-deposit return | `[FILL IN — 45 days after termination]` | Chicago RLTO § 5-12-080; city-specific |
| IL small claims answer | `[FILL IN]` | Confirm per Illinois Supreme Court Rules |
| IL notice of appeal (civil) | `[FILL IN — typically ~30 days after final judgment]` | IL Sup. Ct. R. 303(a); confirm |
| IL statute of limitations — personal injury | `[FILL IN — typically ~2 years]` | 735 ILCS 5/13-202; confirm |
| IL statute of limitations — written contract | `[FILL IN — typically ~10 years]` | 735 ILCS 5/13-206; confirm |
| IL statute of limitations — oral contract | `[FILL IN — typically ~5 years]` | 735 ILCS 5/13-205; confirm |
| IL Human Rights Act lawsuit after IDHR right-to-sue | `[FILL IN — short]` | 775 ILCS 5/7A-102(C-1)(2); confirm |
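
A supervisor can track which rows still need work by scanning the second column for the `[FILL IN` marker. A minimal sketch, assuming one table row per line and no literal `|` inside a cell; `unfilled_rows` and the sample text are hypothetical helpers, not part of the skill.

```python
def unfilled_rows(markdown: str) -> list[str]:
    """Hypothetical helper: list deadline types whose range is still a placeholder."""
    pending = []
    for line in markdown.splitlines():
        if not line.startswith("|"):
            continue  # not a table row
        # Assumes no literal pipe characters inside a cell.
        cells = [cell.strip() for cell in line.strip().strip("|").split("|")]
        if len(cells) >= 2 and "[FILL IN" in cells[1]:
            pending.append(cells[0])
    return pending


sample = "\n".join([
    "| Deadline type | Typical range from triggering event | Notes |",
    "|---|---|---|",
    "| IL small claims answer | `[FILL IN]` | Confirm |",
    "| Rule 4 service of process | 90 days after complaint filed | FRCP 4(m) |",
])

print(unfilled_rows(sample))  # ['IL small claims answer']
```

An empty list shows only that the placeholders are gone, not that the citations were verified.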

## Federal (always loaded alongside any state)

| Deadline type | Typical range from triggering event | Notes |
|---|---|---|
| Federal civil answer (Rule 12(a)) | ~21 days after service (60 / 90 if waived) | FRCP 12(a); confirm by service method |
| Federal MTD / Rule 12 motion | Same as answer window | Filed in lieu of answer; FRCP 12(b) |
| Notice of appeal (federal civil) | ~30 days after judgment entry | FRAP 4(a)(1)(A); 60 days if US is a party |
| Rule 4 service of process | 90 days after complaint filed | FRCP 4(m); court may extend |
| Asylum one-year filing rule | ~1 year from most recent entry | 8 USC § 1158(a)(2)(B); exceptions exist |
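
The federal answer row has three windows and two different triggers: the 21 days run from service, while the 60 and 90 days run from the date the waiver request was sent. A minimal sketch of the raw arithmetic, assuming a private defendant; `ANSWER_DAYS`, its keys, and `raw_answer_date` are hypothetical names.

```python
from datetime import date, timedelta

# Hypothetical keys. Assumes a private defendant under FRCP 12(a)(1)(A).
ANSWER_DAYS = {
    "served": 21,           # trigger: date of service
    "waived_domestic": 60,  # trigger: date the waiver request was sent
    "waived_abroad": 90,    # trigger: same, sent outside any US judicial district
}


def raw_answer_date(trigger: date, method: str) -> date:
    """Add the answer window to the trigger date, with no weekend or holiday rollover."""
    return trigger + timedelta(days=ANSWER_DAYS[method])


trigger = date(2025, 3, 3)
print(raw_answer_date(trigger, "served"))           # 2025-03-24
print(raw_answer_date(trigger, "waived_domestic"))  # 2025-05-02
print(raw_answer_date(trigger, "waived_abroad"))    # 2025-06-01
```

The last date is a Sunday, so FRCP 6(a) would still move it. A raw date is an input to the computation-of-time step, not the deadline.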

## Computation-of-time reminder

- **Illinois courts:** 735 ILCS 5/1-109 (computation of time), Sup. Ct. R. 12 (service-method extensions), local rules for the circuit court handling the matter.
- **Federal courts:** FRCP 6(a), FRCP 6(d).
- **Local rules:** Always confirm. Circuit court of Cook County has its own General Orders and local rules separate from the statewide Supreme Court Rules.
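
A minimal sketch of forward counting under FRCP 6(a)(1) and 6(d), assuming a period stated in days: exclude the trigger day, count every calendar day, and roll a last day that lands on a Saturday, Sunday, or legal holiday to the next court day. `roll_forward`, `federal_deadline`, and the one-entry holiday set are hypothetical, and the sketch ignores backward-counted periods, hour-based periods, and an inaccessible clerk's office.

```python
from datetime import date, timedelta


def roll_forward(day: date, holidays: frozenset[date]) -> date:
    """Advance past Saturdays, Sundays, and listed holidays."""
    while day.weekday() >= 5 or day in holidays:  # 5 = Saturday, 6 = Sunday
        day += timedelta(days=1)
    return day


def federal_deadline(
    trigger: date,
    days: int,
    holidays: frozenset[date] = frozenset(),
    rule_6d: bool = False,
) -> date:
    """Hypothetical helper for a forward-counted period stated in days."""
    # Adding `days` to the trigger excludes the trigger day and counts every day after it.
    due = roll_forward(trigger + timedelta(days=days), holidays)
    if rule_6d:
        # Three days are added after the period would otherwise expire, then rolled again.
        due = roll_forward(due + timedelta(days=3), holidays)
    return due


# Assumption: a partial holiday set for illustration; use the court's full calendar.
holidays = frozenset({date(2025, 7, 4)})

# Day 21 is Friday, July 4, so the date rolls to Monday.
print(federal_deadline(date(2025, 6, 13), 21, holidays))  # 2025-07-07

# A 14-day period after service by mail: July 4 rolls to July 7, plus three days.
print(federal_deadline(date(2025, 6, 20), 14, holidays, rule_6d=True))  # 2025-07-10
```

The `rule_6d` flag is left to the caller because the three days attach only to certain kinds of service under FRCP 5, such as mail, and not to electronic service or to service of the summons. Confirm Illinois dates against the Illinois rules and the local court calendar rather than reusing the federal count.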
